---
name: action-creator
description: Creates user-specific one-click action templates that execute email operations when clicked in the chat interface. Use when the user wants reusable actions for their specific workflows (send a payment reminder to ACME Corp, forward bugs to engineering, archive old newsletters from specific sources).
allowed-tools: Write, Edit, Read, Glob
---

# Action Creator

Creates TypeScript action template files. Each template defines a reusable, user-specific operation that the user can run with one click in the chat interface.

## When to Use This Skill

Use this skill when the user wants to:
- Create reusable actions for their specific workflows ("I often need to send payment reminders to ACME Corp")
- Set up one-click operations for their vendors, customers, or teams ("Forward bugs to the engineering team")
- Automate repetitive email tasks with their specific context ("Archive newsletters from TechCrunch/Morning Brew")
- Build personalized email management tools for their business processes

**Key difference from listeners**: Actions are **user-triggered** (clicked in chat), while listeners are **event-triggered** (automatic).

## How Actions Work

Actions are TypeScript files in `agent/custom_scripts/actions/` that:
1. Export a `config` object defining the template metadata and parameter schema
2. Export a `handler` function that executes the operation with the given parameters
3. Use `ActionContext` methods to perform operations (query the email API, send emails, call AI, etc.)

During a conversation, the agent creates **action instances** by supplying specific parameters to these templates. Each instance appears as a clickable button in the chat.
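
A minimal sketch of the template/instance split: one template can back many instances that differ only in their parameters. The `templateId` and `params` fields follow the example flow at the end of this skill; `TemplateConfig`, `ActionInstance`, `createInstance`, and the second invoice number are hypothetical, not the project's real definitions.

```typescript
// Hypothetical, reduced stand-ins for the project's real types
interface TemplateConfig {
  id: string;
  name: string;
}

interface ActionInstance {
  templateId: string;
  params: Record<string, unknown>;
}

const reminderConfig: TemplateConfig = {
  id: "send_payment_reminder_acme",
  name: "Send payment reminder to ACME Corp"
};

// Hypothetical helper: pairs a template ID with a copy of the parameters
function createInstance(
  template: TemplateConfig,
  params: Record<string, unknown>
): ActionInstance {
  return { templateId: template.id, params: { ...params } };
}

// Two buttons backed by the same template file
const firstInstance = createInstance(reminderConfig, { invoiceNumber: "INV-2024-001" });
const secondInstance = createInstance(reminderConfig, { invoiceNumber: "INV-2024-002" }); // Made-up invoice
```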

## Creating an Action Template

### 1. Understand User-Specific Workflow

Parse the user's request to identify:
- **User context**: Who are their specific vendors/customers/teams?
- **Operation**: What specific action do they need? (send to ACME Corp, forward to engineering team, etc.)
- **Parameters**: What varies per execution? (invoice number, priority level, days old)
- **Frequency**: How often will they use this?
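
One way to apply these answers: user context that never changes becomes a constant in the file, and anything that varies per execution becomes a parameter. A minimal sketch for the ACME reminder, where `ReminderParams`, `buildReminder`, and the body wording are hypothetical:

```typescript
// User context: fixed for this template, so it is hard-coded
const ACME_AP_ADDRESS = "accounts.payable@acmecorp.com";

// Hypothetical type: values that change on every execution
interface ReminderParams {
  invoiceNumber: string;
  amount: string;
  daysPastDue: number;
}

// Hypothetical helper: combines the fixed recipient with per-execution values
function buildReminder(params: ReminderParams) {
  return {
    to: ACME_AP_ADDRESS,
    subject: `Payment Reminder: Invoice ${params.invoiceNumber}`,
    body: `Invoice ${params.invoiceNumber} for ${params.amount} is ${params.daysPastDue} days past due.`
  };
}
```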

### 2. Write the Action Template File

Create a file in `agent/custom_scripts/actions/` with this structure:

```typescript
import type { ActionTemplate, ActionContext, ActionResult } from "../types";

export const config: ActionTemplate = {
  id: "unique_action_id",                    // kebab-case, user-specific
  name: "Human Readable Name",                // For UI display
  description: "What this action does",       // Explain the operation
  icon: "📨",                                 // Optional emoji icon
  parameterSchema: {
    type: "object",
    properties: {
      paramName: {
        type: "string",                      // or "number", "boolean"
        description: "Parameter description",
        enum: ["option1", "option2"],        // Optional: restrict values
        default: "defaultValue"              // Optional: default value
      }
    },
    required: ["paramName"]                  // List required parameters
  }
};

export async function handler(
  params: Record<string, any>,
  context: ActionContext
): Promise<ActionResult> {
  const { paramName } = params;

  context.log(`Starting action: ${config.name}`);

  try {
    // 1. Perform operations using context methods
    // 2. Use AI for intelligent processing if needed
    // 3. Update emails, send emails, etc.

    context.notify("Action completed successfully", {
      type: "success",
      priority: "normal"
    });

    return {
      success: true,
      message: "Action completed successfully",
      data: { /* optional structured data */ },
      refreshInbox: true  // Optional: refresh inbox after action
    };
  } catch (error: any) {
    context.log(`Action failed: ${error}`, "error");
    return {
      success: false,
      message: `Failed: ${error.message}`
    };
  }
}
```

### 3. File Naming Convention

Use kebab-case that reflects the **user-specific** operation:
- `send-payment-reminder-to-acme.ts` (not `send-email.ts`)
- `forward-bugs-to-engineering.ts` (not `forward-email.ts`)
- `archive-newsletters-from-techcrunch.ts` (not `archive-emails.ts`)
- `summarize-weekly-updates-from-ceo.ts` (not `summarize-emails.ts`)

**Important**: Templates should be specific to the user's actual workflows, vendors, teams, and processes.
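
File names use hyphens, while the example IDs in this skill (`unique_action_id`, `send_payment_reminder_acme`) use underscores. A minimal sketch that derives both from one phrase, assuming plain ASCII input; `toWords`, `toFileName`, and `toActionId` are hypothetical helpers:

```typescript
// Hypothetical helper: lowercases and splits on anything that is not a-z or 0-9
function toWords(phrase: string): string[] {
  return phrase
    .toLowerCase()
    .split(/[^a-z0-9]+/)
    .filter((word) => word.length > 0);
}

// Hypothetical helper: kebab-case file name
function toFileName(phrase: string): string {
  return `${toWords(phrase).join("-")}.ts`;
}

// Hypothetical helper: snake_case template ID
function toActionId(phrase: string): string {
  return toWords(phrase).join("_");
}

toFileName("Forward bugs to engineering"); // "forward-bugs-to-engineering.ts"
toActionId("Forward bugs to engineering"); // "forward_bugs_to_engineering"
```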

### 4. Available Context Methods

The `ActionContext` provides these capabilities:

```typescript
// Email API operations
const emails = await context.emailAPI.getInbox({ limit: 30, includeRead: false });
const results = await context.emailAPI.searchEmails({ from: "sender@example.com" });
const results = await context.emailAPI.searchWithGmailQuery("from:sender after:2024/01/01");
const emails = await context.emailAPI.getEmailsByIds(["id1", "id2"]);
const email = await context.emailAPI.getEmailById("email-id");

// Direct email operations
await context.archiveEmail(emailId);
await context.starEmail(emailId);
await context.unstarEmail(emailId);
await context.markAsRead(emailId);
await context.markAsUnread(emailId);
await context.addLabel(emailId, "label-name");
await context.removeLabel(emailId, "label-name");

// Send emails
const result = await context.sendEmail({
  to: "recipient@example.com",
  subject: "Email subject",
  body: "Email body content",
  cc: "cc@example.com",           // Optional
  bcc: "bcc@example.com",          // Optional
  replyTo: "reply@example.com"     // Optional
});

// AI-powered processing (ResultType is a placeholder for the result shape you expect)
const analysis = await context.callAgent<ResultType>({
  prompt: "Analyze this email and extract key info...",
  systemPrompt: "You are an expert at...",  // Optional
  tools: ["Read", "WebSearch"],              // Optional
  maxTokens: 2000                            // Optional
});

// Session messaging (inject into chat)
context.addUserMessage("User said this");
context.addAssistantMessage("Assistant responds");
context.addSystemMessage("System notification");

// Notifications
context.notify("Operation completed", {
  priority: "high" | "normal" | "low",
  type: "info" | "success" | "warning" | "error"
});

// External API access
const response = await context.fetch("https://api.example.com/data");
const data = await response.json();

// Logging (visible in server logs)
context.log("Info message", "info");
context.log("Warning message", "warn");
context.log("Error message", "error");
```
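
Because a handler reaches the mailbox through `context`, it can be tried out against a stub before it touches real email. A minimal sketch: `MiniContext` is a subset of `ActionContext` (where `searchWithGmailQuery` returns `Promise<Email[]>`, cut down here to the `messageId` field), and `starCeoUpdates`, `makeStubContext`, the `ceo@company.com` address, and the `CEO` label are hypothetical.

```typescript
// Subset of ActionContext; Email is cut down to its messageId field
interface MiniContext {
  emailAPI: {
    searchWithGmailQuery(query: string): Promise<{ messageId: string }[]>;
  };
  starEmail(id: string): Promise<void>;
  addLabel(id: string, label: string): Promise<void>;
  log(message: string, level?: "info" | "warn" | "error"): void;
}

// Hypothetical handler body: star and label each matching email
async function starCeoUpdates(context: MiniContext) {
  const emails = await context.emailAPI.searchWithGmailQuery("from:ceo@company.com is:unread");
  for (const email of emails) {
    await context.starEmail(email.messageId);
    await context.addLabel(email.messageId, "CEO");
  }
  context.log(`Starred ${emails.length} emails`, "info");
  return { success: true, message: `Starred ${emails.length} emails` };
}

// Hypothetical stub: returns fixed IDs and records star/label calls
function makeStubContext(ids: string[], calls: string[]): MiniContext {
  return {
    emailAPI: {
      searchWithGmailQuery: async () => ids.map((messageId) => ({ messageId }))
    },
    starEmail: async (id) => { calls.push(`star:${id}`); },
    addLabel: async (id, label) => { calls.push(`label:${id}:${label}`); },
    log: () => {}
  };
}
```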

## Action Result

Always return an `ActionResult` object:

```typescript
return {
  success: true,                          // Required: boolean
  message: "Human-readable result",       // Required: string
  data: { key: "value" },                 // Optional: structured data
  suggestedActions: [],                   // Optional: follow-up actions
  refreshInbox: true                      // Optional: refresh inbox
};
```
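
Small helpers can keep results consistent across handlers. A minimal sketch, using `ActionResult` from `../types`; `succeed` and `fail` are hypothetical names.

```typescript
import type { ActionResult } from "../types";

// Hypothetical helper: success result with optional extra fields
function succeed(
  message: string,
  extra: Pick<ActionResult, "data" | "refreshInbox"> = {}
): ActionResult {
  return { success: true, message, ...extra };
}

// Hypothetical helper: failure result from any thrown value
function fail(error: unknown): ActionResult {
  const reason = error instanceof Error ? error.message : String(error);
  return { success: false, message: `Failed: ${reason}` };
}
```

`fail` accepts `unknown` because JavaScript can throw any value; reading `.message` from a thrown string yields `undefined`.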

## Examples and Templates

Reference the template files for common patterns:

- **[send-payment-reminder.ts](templates/send-payment-reminder.ts)**: Send invoice reminders to a specific vendor
- **[forward-bug-report.ts](templates/forward-bug-report.ts)**: Forward bugs to engineering with AI analysis
- **[archive-old-newsletters.ts](templates/archive-old-newsletters.ts)**: Archive newsletters from specific sources

## Best Practices

1. **User-Specific Templates**: Tailor templates to the user's actual vendors, customers, teams, and processes
2. **Descriptive Naming**: Use specific names that reflect the operation (not generic ones like "send-email")
3. **Rich Parameter Schemas**: Give every parameter a clear type and description
4. **AI-Powered**: Use `context.callAgent()` for steps that need judgment, such as analyzing or summarizing an email
5. **Error Handling**: Always wrap operations in try-catch and return meaningful errors
6. **Clear Messages**: Return human-readable success/failure messages
7. **Idempotency**: Design handlers to be safely re-runnable when possible
8. **Logging**: Use `context.log()` for debugging and to leave an audit trail

## Parameter Schema Guidelines

Define parameters using JSON Schema:

```typescript
parameterSchema: {
  type: "object",
  properties: {
    // String parameter
    emailId: {
      type: "string",
      description: "Email ID to process"
    },

    // Number parameter with default
    daysOld: {
      type: "number",
      description: "Number of days old",
      default: 30
    },

    // Enum parameter (dropdown)
    priority: {
      type: "string",
      description: "Priority level",
      enum: ["P0 - Critical", "P1 - High", "P2 - Medium", "P3 - Low"]
    },

    // Boolean parameter
    sendNotification: {
      type: "boolean",
      description: "Send notification when complete"
    }
  },
  required: ["emailId", "priority"]  // List required params
}
```
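
This skill does not say whether the runtime fills in defaults or validates parameters before calling the handler, so a handler may want to do it defensively. A minimal sketch covering only the keywords used above (`type`, `enum`, `default`, `required`), not full JSON Schema; the interfaces and `resolveParams` are hypothetical.

```typescript
// Hypothetical types covering only the keywords used in this skill
interface PropertySchema {
  type: "string" | "number" | "boolean";
  description?: string;
  enum?: unknown[];
  default?: unknown;
}

interface ParameterSchema {
  type: "object";
  properties: Record<string, PropertySchema>;
  required?: string[];
}

// Hypothetical helper: applies defaults, then checks required, type, and enum
function resolveParams(schema: ParameterSchema, input: Record<string, unknown>) {
  const values: Record<string, unknown> = {};
  const errors: string[] = [];

  for (const [key, prop] of Object.entries(schema.properties)) {
    const value = input[key] ?? prop.default;
    if (value === undefined) {
      if (schema.required?.includes(key)) {
        errors.push(`Missing required parameter: ${key}`);
      }
    } else if (typeof value !== prop.type) {
      errors.push(`${key} must be a ${prop.type}`);
    } else if (prop.enum && !prop.enum.includes(value)) {
      errors.push(`${key} must be one of: ${prop.enum.join(", ")}`);
    } else {
      values[key] = value;
    }
  }
  return { values, errors };
}
```

If `errors` is non-empty, the handler can return `success: false` with the joined messages before touching any email.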

## Creating the File

When the user requests an action template:

1. **Clarify user-specific context**:
   - Who are their vendors/customers/teams?
   - What are their specific workflows?
   - What parameters vary per execution?

2. **Write the TypeScript file** in `agent/custom_scripts/actions/`

3. **Use the Write tool** to create the file with:
   - Type imports from `../types`
   - A user-specific config (not generic)
   - A parameter schema with all required fields
   - A handler with error handling
   - Clear success/failure messages

4. **Check parameters**: Ensure every name listed in `required` is defined in `properties`

5. **Confirm with the user** that the action matches their workflow
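
The parameter check in step 4 can be sketched as a comparison between `required` and `properties`. `findUndefinedRequired` is a hypothetical helper, not part of the project:

```typescript
// Hypothetical helper: names listed in `required` but missing from `properties`
function findUndefinedRequired(schema: {
  properties: Record<string, unknown>;
  required?: string[];
}): string[] {
  const defined = Object.keys(schema.properties);
  return (schema.required ?? []).filter((key) => !defined.includes(key));
}

// "priority" is required but never defined, so it is reported
findUndefinedRequired({
  properties: { emailId: { type: "string" } },
  required: ["emailId", "priority"]
}); // ["priority"]
```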

## Common Patterns

### 1. Send Email to Specific Recipient
Use user-specific recipient → Compose email from template → Send → Return result

```typescript
const body = `Hi ${recipientName},
Your invoice ${invoiceNumber} for ${amount} is ${daysPastDue} days past due...`;

await context.sendEmail({
  to: "accounts.payable@acmecorp.com",
  subject: `Payment Reminder: Invoice ${invoiceNumber}`,
  body
});
```

### 2. Bulk Email Operation
Search emails → Filter → Apply operation to each → Return count

```typescript
const emails = await context.emailAPI.searchWithGmailQuery(query);
for (const email of emails) {
  await context.archiveEmail(email.messageId);
}
return { success: true, message: `Archived ${emails.length} emails` };
```
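
In that loop, one failed call aborts the remaining emails. A minimal sketch that builds `query` and keeps going on per-email failures, assuming `searchWithGmailQuery` accepts Gmail's `OR` and `older_than:` operators; `buildNewsletterQuery` and `archiveAll` are hypothetical.

```typescript
// Hypothetical helper: assumes Gmail's OR and older_than: operators are supported
function buildNewsletterQuery(senders: string[], daysOld: number): string {
  const from = senders.map((sender) => `from:${sender}`).join(" OR ");
  return `(${from}) older_than:${daysOld}d`;
}

// Hypothetical helper: tries every ID and collects the ones that fail
async function archiveAll(ids: string[], archiveEmail: (id: string) => Promise<void>) {
  const failed: string[] = [];
  for (const id of ids) {
    try {
      await archiveEmail(id);
    } catch {
      failed.push(id);
    }
  }
  const archived = ids.length - failed.length;
  return {
    success: failed.length === 0,
    message: `Archived ${archived} of ${ids.length} emails`,
    data: { failed },
    refreshInbox: archived > 0
  };
}
```

Inside a handler, this would be called as `archiveAll(emails.map((e) => e.messageId), (id) => context.archiveEmail(id))`.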

### 3. AI-Powered Email Processing
Get email → Call AI to analyze → Use AI result → Take action → Return summary

```typescript
const email = await context.emailAPI.getEmailById(emailId);
const analysis = await context.callAgent({
  prompt: `Analyze this bug report: ${email.body}...`,
  maxTokens: 1000
});
await context.sendEmail({ to: "engineering@company.com", ... });
```
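
A type argument on `callAgent` is erased at runtime, so structured AI output may be worth checking before the handler acts on it. A minimal sketch; `BugAnalysis`, its fields, and `parseAnalysis` are hypothetical.

```typescript
const PRIORITIES = ["P0 - Critical", "P1 - High", "P2 - Medium", "P3 - Low"];

// Hypothetical shape requested in the prompt
interface BugAnalysis {
  summary: string;
  priority: string;
}

// Hypothetical helper: returns null unless the result matches BugAnalysis
function parseAnalysis(value: unknown): BugAnalysis | null {
  if (typeof value !== "object" || value === null) return null;

  const { summary, priority } = value as Record<string, unknown>;
  if (typeof summary !== "string" || typeof priority !== "string") return null;
  return PRIORITIES.includes(priority) ? { summary, priority } : null;
}
```

On `null`, the handler can return `success: false` instead of sending an email built from malformed output.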

### 4. Email Forwarding with Enhancement
Get email → AI analysis → Compose enhanced forward → Send → Label original

```typescript
const email = await context.emailAPI.getEmailById(emailId);
const analysis = await context.callAgent({ /* analyze */ });
await context.sendEmail({
  to: "team@company.com",
  subject: `[${priority}] ${email.subject}`,
  body: `AI Analysis:\n${analysis}\n\nOriginal:\n${email.body}`
});
await context.addLabel(emailId, "FORWARDED");
```

## Type Imports

Always import types from the correct location:

```typescript
import type { ActionTemplate, ActionContext, ActionResult } from "../types";

// ActionTemplate: Template metadata and parameter schema
// ActionContext: Runtime context with all capabilities
// ActionResult: Return type for handler function
```

## How Users Trigger Actions

After you create an action template:

1. **Agent discovers template**: During the conversation, the agent reads the available actions
2. **Agent creates instance**: The agent provides specific parameters for the user's situation
3. **User sees button**: The action instance appears as a clickable button in the chat
4. **User clicks**: The action executes with the pre-filled parameters
5. **Result appears**: A success or failure message is shown in the chat

Example flow:
```
User: "I need to follow up on the ACME invoice"
Agent: [searches emails, finds Invoice #2024-001 is 15 days overdue]
Agent: Creates action instance with parameters:
  {
    templateId: "send_payment_reminder_acme",
    params: { invoiceNumber: "INV-2024-001", amount: "$5,000", daysPastDue: 15 }
  }
User: [sees button "Send payment reminder to ACME Corp for Invoice #2024-001"]
User: [clicks button]
Action: Executes, sends email, returns "Payment reminder sent to ACME Corp"
```
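
The click step amounts to looking up a handler by `templateId` and calling it with the stored `params`. A minimal sketch of that idea, not the ActionsManager implementation: `handlers`, `onButtonClick`, and the local types are hypothetical, and the `context` argument is omitted for brevity.

```typescript
// Hypothetical, reduced types; the real handler also receives an ActionContext
interface ClickResult {
  success: boolean;
  message: string;
}

interface ClickedInstance {
  templateId: string;
  params: Record<string, unknown>;
}

type Handler = (params: Record<string, unknown>) => Promise<ClickResult>;

// Hypothetical registry keyed by template ID
const handlers = new Map<string, Handler>();

// Stub handler: returns the message without sending anything
handlers.set("send_payment_reminder_acme", async () => ({
  success: true,
  message: "Payment reminder sent to ACME Corp"
}));

// Hypothetical dispatcher: runs the matching handler with the pre-filled params
async function onButtonClick(instance: ClickedInstance): Promise<ClickResult> {
  const handler = handlers.get(instance.templateId);
  if (!handler) {
    return { success: false, message: `Unknown template: ${instance.templateId}` };
  }
  return handler(instance.params);
}
```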

## Reference

See `ACTIONS_SPEC.md` in the project root for the full specification, including:
- Complete type definitions
- ActionsManager implementation
- WebSocket protocol
- Frontend integration
- Advanced examples
- Logging and audit trail
