---
name: listener-creator
description: Creates event-driven email listeners that monitor for specific conditions (such as urgent emails from a boss, newsletters to archive, or package tracking updates) and execute custom actions. Use when the user wants to be notified about emails, handle certain emails automatically, or set up email automation workflows.
allowed-tools: Write, Edit, Read, Glob
---

# Listener Creator

Creates TypeScript listener files that monitor email events and execute custom logic when conditions are met.

## When to Use This Skill

Use this skill when the user wants to:
- Get notifications about specific emails ("notify me when boss sends urgent emails")
- Automatically handle certain emails ("auto-archive newsletters")
- Monitor for patterns ("watch for package tracking emails")
- Set up scheduled actions ("daily email summary at 9am")
- Create custom email workflows

## How Listeners Work

Listeners are TypeScript files in `agent/custom_scripts/listeners/` that:
1. Export a `config` object defining the event type and metadata
2. Export a `handler` function that filters and processes events
3. Use `ListenerContext` methods to perform actions (notify, archive, star, etc.)

The system automatically loads enabled listeners and executes them when matching events occur.
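
A minimal sketch of that load-and-run step, to show how `enabled` and `event` decide whether a handler runs. The `dispatch` function, the `LoadedListener` shape, and the trimmed-down types are assumptions for illustration, not the actual ListenersManager code.

```typescript
// Assumption: minimal stand-ins for the real types in "../types".
interface ListenerConfig {
  id: string;
  enabled: boolean;
  event: string;
}
interface ListenerContext {
  notify(message: string): Promise<void>;
}

// Hypothetical shape of one loaded listener file.
interface LoadedListener {
  config: ListenerConfig;
  handler: (data: unknown, context: ListenerContext) => Promise<void>;
}

// Hypothetical dispatcher: runs each enabled listener whose event matches,
// and returns the IDs of the handlers that finished without throwing.
export async function dispatch(
  listeners: LoadedListener[],
  event: string,
  data: unknown,
  context: ListenerContext
): Promise<string[]> {
  const completed: string[] = [];
  for (const listener of listeners) {
    if (!listener.config.enabled || listener.config.event !== event) continue;
    try {
      await listener.handler(data, context);
      completed.push(listener.config.id);
    } catch (error) {
      // Log and continue so one failing listener does not block the rest.
      console.error(`Listener ${listener.config.id} failed:`, error);
    }
  }
  return completed;
}
```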

## Creating a Listener

### 1. Understand the User's Intent

Parse the user's request to identify:
- **Event type**: What triggers this listener? (`email_received`, `email_sent`, `email_starred`, `email_archived`, `email_labeled`, `scheduled_time`)
- **Filter conditions**: What specific emails/events to match? (sender, subject keywords, time-based)
- **Actions**: What should happen? (notify, archive, star, mark as read, add label)
- **Priority**: How urgent is this? (high/normal/low)
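
As a rough sketch, the request "notify me when boss sends urgent emails" breaks down into these four parts as shown here. The `ListenerIntent` type, its field names, and `needsAi` are hypothetical planning aids, not part of the listener API.

```typescript
// Hypothetical planning type: one group of fields per question above.
interface ListenerIntent {
  event: string;                       // Event type
  sender?: string;                     // Identity filter, checked in code
  contentCondition?: string;           // Content filter, judged by AI
  actions: Array<"notify" | "archive" | "star" | "markAsRead" | "addLabel">;
  priority: "high" | "normal" | "low";
}

export const bossUrgent: ListenerIntent = {
  event: "email_received",
  sender: "boss@company.com",
  contentCondition: "urgent or time-sensitive",
  actions: ["notify"],
  priority: "high"
};

// Hypothetical helper: any condition on content calls for context.callAgent().
export function needsAi(intent: ListenerIntent): boolean {
  return intent.contentCondition !== undefined;
}
```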

### 2. Choose an Event Type

```typescript
// Available event types:
- "email_received"  // Most common - new email arrives
- "email_sent"      // User sends an email
- "email_starred"   // Email is starred
- "email_archived"  // Email is archived
- "email_labeled"   // Label added to email
- "scheduled_time"  // Time-based (cron) - requires scheduler setup
```

### 3. Write the Listener File

Create a file in `agent/custom_scripts/listeners/` with this structure:

```typescript
import type { ListenerConfig, Email, ListenerContext } from "../types";

export const config: ListenerConfig = {
  id: "unique_listener_id",           // kebab-case, descriptive
  name: "Human Readable Name",         // For UI display
  description: "What this does",       // Optional but helpful
  enabled: true,                       // Start enabled
  event: "email_received"              // Event type
};

export async function handler(email: Email, context: ListenerContext): Promise<void> {
  // 1. Basic filter (identity/sender only)
  if (!email.from.includes("example@email.com")) return;

  // 2. Use AI for intelligent classification (PREFERRED over keyword matching)
  const analysis = await context.callAgent<{ isUrgent: boolean; reason: string }>({
    prompt: `Is this email urgent?\nSubject: ${email.subject}\nBody: ${email.body.substring(0, 500)}`,
    schema: {
      type: "object",
      properties: {
        isUrgent: { type: "boolean" },
        reason: { type: "string" }
      },
      required: ["isUrgent", "reason"]
    },
    model: "haiku"
  });

  if (!analysis.isUrgent) return;

  // 3. Perform actions via context methods
  await context.notify(`Urgent email: ${email.subject}\n${analysis.reason}`, {
    priority: "high"
  });

  await context.starEmail(email.messageId);
}
```

### 4. File Naming Convention

Use kebab-case matching the listener's purpose:
- `boss-urgent-watcher.ts`
- `auto-archive-newsletters.ts`
- `package-tracking.ts`
- `daily-summary.ts`
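
One way to derive such a filename from a short description is sketched here. The `toListenerFilename` helper is hypothetical and assumes the description is plain ASCII text.

```typescript
// Hypothetical helper: converts a short purpose into a kebab-case filename.
export function toListenerFilename(purpose: string): string {
  const slug = purpose
    .toLowerCase()
    .replace(/[^a-z0-9]+/g, "-") // Collapse each run of other characters to one hyphen
    .replace(/^-|-$/g, "");      // Drop a leading or trailing hyphen
  if (slug === "") throw new Error("Purpose must contain a letter or digit");
  return `${slug}.ts`;
}

toListenerFilename("Boss Urgent Watcher"); // "boss-urgent-watcher.ts"
```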

### 5. Available Context Methods

The `ListenerContext` provides these methods:

```typescript
// Notifications
await context.notify(message, { priority: "high" | "normal" | "low" });

// Email actions
await context.archiveEmail(emailId);
await context.starEmail(emailId);
await context.unstarEmail(emailId);
await context.markAsRead(emailId);
await context.markAsUnread(emailId);
await context.addLabel(emailId, "label-name");
await context.removeLabel(emailId, "label-name");

// AI-powered analysis
const result = await context.callAgent<ResultType>({
  prompt: "Your prompt with email content",
  schema: {
    type: "object",
    properties: { field: { type: "string" } },
    required: ["field"]
  },
  model: "haiku" // or "sonnet" or "opus"
});
```

## Recommended Approach: AI-Powered Classification

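**Default to using `context.callAgent()` for intelligent decision-making** instead of hard-coded keyword lists. Because the model weighs context, it can catch urgent emails that contain none of the expected keywords and skip routine emails that happen to contain them.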

```typescript
// PREFERRED: AI-based urgency detection
const analysis = await context.callAgent<{ isUrgent: boolean; reason: string }>({
  prompt: `Analyze if this email is urgent:
Subject: ${email.subject}
Body: ${email.body.substring(0, 500)}

Is this email urgent or time-sensitive? Consider context, not just keywords.`,

  schema: {
    type: "object",
    properties: {
      isUrgent: { type: "boolean" },
      reason: { type: "string" }
    },
    required: ["isUrgent", "reason"]
  },
  model: "haiku" // Fast and cost-effective
});

if (analysis.isUrgent) {
  await context.notify(`Urgent: ${email.subject}\n${analysis.reason}`);
}

// AVOID: Hard-coded keyword lists (brittle and prone to false positives)
// const isUrgent = subject.includes("urgent") || subject.includes("asap");
```

## Examples and Templates

Reference the template files for common patterns:

- **[ai-classifier.ts](templates/ai-classifier.ts)**: ⭐ AI-powered email classification (RECOMMENDED)
- **[urgent-watcher.ts](templates/urgent-watcher.ts)**: AI-based urgent email detection
- **[auto-archive.ts](templates/auto-archive.ts)**: Automatically archives newsletters
- **[package-tracker.ts](templates/package-tracker.ts)**: Package tracking with status extraction

## Best Practices

1. **Prefer AI Classification**: Use `context.callAgent()` instead of hard-coded keyword lists for intelligent decision-making
2. **Filter Early**: Return early if email doesn't match basic criteria (like sender)
3. **Clear IDs**: Use descriptive, unique listener IDs
4. **Error Handling**: Wrap context method calls in try-catch when appropriate
5. **Performance**: Use "haiku" model for fast AI classification (< 1 second typical)
6. **Notify Wisely**: Only notify when truly important
7. **Avoid Hard-Coded Lists**: Let AI determine urgency, importance, or categories instead of keyword matching
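
A minimal sketch combining early filtering with error handling, assuming context methods reject their promise on failure. The inline interfaces are simplified stand-ins for `../types`, and treating a failed classification as urgent is an assumed policy, not a requirement.

```typescript
// Assumption: minimal stand-ins for the real types in "../types".
interface Email {
  messageId: string;
  from: string;
  subject: string;
}
interface ListenerContext {
  notify(message: string, options?: { priority: "high" | "normal" | "low" }): Promise<void>;
  starEmail(emailId: string): Promise<void>;
  callAgent<T>(request: { prompt: string; schema: object; model: string }): Promise<T>;
}

export async function handler(email: Email, context: ListenerContext): Promise<void> {
  // Filter early: other senders never trigger an AI call.
  if (!email.from.includes("boss@company.com")) return;

  let isUrgent: boolean;
  try {
    const analysis = await context.callAgent<{ isUrgent: boolean }>({
      prompt: `Is this email urgent?\nSubject: ${email.subject}`,
      schema: {
        type: "object",
        properties: { isUrgent: { type: "boolean" } },
        required: ["isUrgent"]
      },
      model: "haiku"
    });
    isUrgent = analysis.isUrgent;
  } catch (error) {
    // Assumed policy: if classification fails, notify rather than miss the email.
    console.error("Classification failed:", error);
    isUrgent = true;
  }
  if (!isUrgent) return;

  await context.notify(`Urgent email: ${email.subject}`, { priority: "high" });

  try {
    await context.starEmail(email.messageId);
  } catch (error) {
    // Starring is secondary, so log the failure instead of rethrowing it.
    console.error("Could not star email:", error);
  }
}
```

For destructive actions such as archiving, the opposite fallback (do nothing when classification fails) is usually the safer choice.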

## Type Imports

Always import types from `../types`, using the one import line that matches the listener's event:

```typescript
// For email event listeners, including email_labeled:
import type { ListenerConfig, Email, ListenerContext } from "../types";

// For scheduled listeners (no Email argument), use this line instead:
// import type { ListenerConfig, ListenerContext } from "../types";
```

## Common Patterns

### AI-Powered (PREFERRED)
Basic filter (sender/type) → Call AI agent for intelligent classification → Act on AI result → Notify if important

**This is the recommended approach** for most listeners as it:
- Avoids brittle keyword matching
- Adapts to nuanced language and context
- Makes better decisions about urgency and categorization
- Reduces false positives
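
A sketch of this pattern applied to categorization rather than urgency. The category names, the `@company.com` filter, and the inline interfaces are assumptions, as is `callAgent` honoring the JSON Schema `enum` keyword.

```typescript
// Assumption: minimal stand-ins for the real types in "../types".
interface Email {
  messageId: string;
  from: string;
  subject: string;
  body: string;
}
interface ListenerContext {
  notify(message: string, options?: { priority: "high" | "normal" | "low" }): Promise<void>;
  addLabel(emailId: string, label: string): Promise<void>;
  callAgent<T>(request: { prompt: string; schema: object; model: string }): Promise<T>;
}

// Hypothetical categories; replace them with ones that fit the user's request.
type Category = "action-needed" | "fyi" | "other";

export async function handler(email: Email, context: ListenerContext): Promise<void> {
  // 1. Basic filter
  if (!email.from.includes("@company.com")) return;

  // 2. AI classification (assumes `enum` constrains the returned value)
  const { category } = await context.callAgent<{ category: Category }>({
    prompt: `Categorize this email.\nSubject: ${email.subject}\nBody: ${email.body.substring(0, 500)}`,
    schema: {
      type: "object",
      properties: { category: { type: "string", enum: ["action-needed", "fyi", "other"] } },
      required: ["category"]
    },
    model: "haiku"
  });

  // 3. Act on the result: label everything except "other"
  if (category === "other") return;
  await context.addLabel(email.messageId, category);

  // 4. Notify only when the user has to do something
  if (category === "action-needed") {
    await context.notify(`Action needed: ${email.subject}`, { priority: "high" });
  }
}
```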

### Simple Notification (Use sparingly)
Basic filter (sender only) → Notify → Optional star/label

**Only use this when**: The trigger is purely identity-based (e.g., "notify me about ALL emails from X")
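
A minimal sketch of an identity-only handler. The address `vip@example.com` is a placeholder and the inline interfaces are simplified stand-ins for `../types`.

```typescript
// Assumption: minimal stand-ins for the real types in "../types".
interface Email {
  messageId: string;
  from: string;
  subject: string;
}
interface ListenerContext {
  notify(message: string): Promise<void>;
  starEmail(emailId: string): Promise<void>;
}

const SENDER = "vip@example.com"; // Hypothetical placeholder address

export async function handler(email: Email, context: ListenerContext): Promise<void> {
  // Case-insensitive sender check; no AI call is needed.
  if (!email.from.toLowerCase().includes(SENDER)) return;

  await context.notify(`New email from ${SENDER}: ${email.subject}`);
  await context.starEmail(email.messageId); // Optional
}
```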

### Auto-Archive
Basic filter → Archive → Mark as read → Optional notify
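
The steps above can be sketched as follows, assuming the user has named the newsletter sender. The address `newsletter@example.com` is a placeholder and the inline interfaces are simplified stand-ins for `../types`.

```typescript
// Assumption: minimal stand-ins for the real types in "../types".
interface Email {
  messageId: string;
  from: string;
  subject: string;
}
interface ListenerContext {
  notify(message: string, options?: { priority: "high" | "normal" | "low" }): Promise<void>;
  archiveEmail(emailId: string): Promise<void>;
  markAsRead(emailId: string): Promise<void>;
}

const NEWSLETTER_SENDER = "newsletter@example.com"; // Hypothetical placeholder address

export async function handler(email: Email, context: ListenerContext): Promise<void> {
  if (!email.from.toLowerCase().includes(NEWSLETTER_SENDER)) return;

  // If archiving rejects, the later calls are skipped and the email stays unread.
  await context.archiveEmail(email.messageId);
  await context.markAsRead(email.messageId);

  // Optional: a low-priority record of what was archived.
  await context.notify(`Archived: ${email.subject}`, { priority: "low" });
}
```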

### Scheduled
Run at specific time → Query emails → Analyze → Send summary
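
The context methods listed in this skill do not include an email query, so this sketch takes a hypothetical `fetchEmailsSince` function as a parameter. That function, the factory name, the 24-hour window, and the inline interfaces are all assumptions.

```typescript
// Assumption: minimal stand-ins for the real types in "../types".
interface Email {
  from: string;
  subject: string;
}
interface ListenerContext {
  notify(message: string): Promise<void>;
  callAgent<T>(request: { prompt: string; schema: object; model: string }): Promise<T>;
}

const DAY_MS = 24 * 60 * 60 * 1000;

// Hypothetical factory: fetchEmailsSince is an assumed query function,
// not a documented ListenerContext method.
export function createDailySummaryHandler(fetchEmailsSince: (since: Date) => Promise<Email[]>) {
  return async (data: { timestamp: Date }, context: ListenerContext): Promise<void> => {
    // Query the 24 hours before the scheduled run.
    const emails = await fetchEmailsSince(new Date(data.timestamp.getTime() - DAY_MS));
    if (emails.length === 0) return;

    // Analyze senders and subjects only, which keeps the prompt short.
    const lines = emails.map((email) => `- ${email.from}: ${email.subject}`).join("\n");
    const { summary } = await context.callAgent<{ summary: string }>({
      prompt: `Summarize these emails in a few sentences:\n${lines}`,
      schema: {
        type: "object",
        properties: { summary: { type: "string" } },
        required: ["summary"]
      },
      model: "haiku"
    });

    await context.notify(`Daily summary (${emails.length} emails):\n${summary}`);
  };
}
```

A listener file could then export the returned function as `handler`, passing in whichever query function the project provides.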

## Creating the File

When the user requests a listener:

1. **Ask clarifying questions** if the intent is unclear:
   - Who is the sender? What keywords?
   - What action should happen?
   - How urgent is this?

2. **Choose the right event type** (usually `email_received`)

3. **Write the TypeScript file** in `agent/custom_scripts/listeners/`

4. **Use the Write tool** to create the file with:
   - Proper imports
   - Descriptive config
   - Handler with early filtering
   - Appropriate context method calls

5. **Return a reference to the listener** using `[listener:filename.ts]` notation (e.g., `[listener:boss-urgent-watcher.ts]`) so the UI can parse and link it

6. **Confirm with the user** that the listener matches their intent

### Output Format Example

When presenting a created listener to the user, use this format:

```markdown
Created listener: [listener:boss-urgent-watcher.ts]

This listener will:
- Monitor emails from boss@company.com
- Use AI to detect urgent emails (not just keywords)
- Send high-priority notifications for truly urgent emails
- Star emails that require immediate action
```
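
Here is a sketch of how a UI might find these references. The regular expression and `extractListenerRefs` are this example's own, based on the kebab-case naming convention, not the actual UI parser.

```typescript
// Hypothetical parser: returns the filename from each [listener:filename.ts] reference.
export function extractListenerRefs(text: string): string[] {
  // Matches kebab-case filenames: lowercase letters, digits, and hyphens.
  const pattern = /\[listener:([a-z0-9-]+\.ts)\]/g;
  const files: string[] = [];
  let match: RegExpExecArray | null;
  while ((match = pattern.exec(text)) !== null) {
    files.push(match[1]);
  }
  return files;
}

extractListenerRefs("Created listener: [listener:boss-urgent-watcher.ts]");
// ["boss-urgent-watcher.ts"]
```

Under this pattern, a space after the colon or a missing `.ts` extension produces no match.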

## When to Use AI vs Simple Filtering

**Use AI (`context.callAgent()`) when:**
- Detecting urgency, importance, or sentiment
- Classifying email content or intent
- Extracting structured data from email bodies
- Making nuanced decisions based on context
- Any logic that involves "understanding" the email content

**Use simple filtering when:**
- Checking exact sender/recipient
- Basic pattern matching on email fields (e.g., "from specific domain")
- Identity-based triggers (e.g., "all emails from X person")

**Default to AI unless the filter is purely identity-based.**
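
For identity-based filters, a substring check can match too much: `"bigboss@company.com".includes("boss@company.com")` is `true`. This sketch compares the parsed address instead. It assumes `email.from` is either a bare address or `Name <address>`, and the helper names are hypothetical.

```typescript
// Hypothetical helper. Assumes "addr" or "Name <addr>" format.
export function senderAddress(from: string): string {
  // Read the trailing <...> so text in the display name is ignored.
  const match = /<([^<>]+)>\s*$/.exec(from);
  return (match ? match[1] : from).trim().toLowerCase();
}

// Exact sender match.
export function isFrom(from: string, address: string): boolean {
  return senderAddress(from) === address.toLowerCase();
}

// Domain match; the "@" prefix excludes look-alike domains and subdomains.
export function isFromDomain(from: string, domain: string): boolean {
  return senderAddress(from).endsWith(`@${domain.toLowerCase()}`);
}

isFrom("Boss <boss@company.com>", "boss@company.com"); // true
isFrom("bigboss@company.com", "boss@company.com");     // false
```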

## Scheduled Listeners

For time-based actions (daily summaries, weekly reports):

```typescript
export const config: ListenerConfig = {
  id: "daily_summary",
  name: "Daily Email Summary",
  enabled: true,
  event: "scheduled_time"
  // Note: Cron schedule configured separately in scheduler
};

export async function handler(
  data: { timestamp: Date },
  context: ListenerContext
): Promise<void> {
  // Your scheduled logic here
  await context.notify("Good morning! Your daily summary...");
}
```

Note: Scheduled listeners require cron scheduler configuration outside the listener file.
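
To illustrate what that external scheduler supplies, this sketch swaps cron for a plain `setTimeout` loop that calls a callback with `{ timestamp }` once a day in local time. `nextRunAt` and `scheduleDaily` are hypothetical names, not the project's scheduler.

```typescript
// Hypothetical helper: the first occurrence of hour:00 local time after `after`.
export function nextRunAt(after: Date, hour: number): Date {
  const next = new Date(after.getTime());
  next.setHours(hour, 0, 0, 0);
  if (next.getTime() <= after.getTime()) next.setDate(next.getDate() + 1);
  return next;
}

// Hypothetical stand-in for cron: runs the callback daily while the process is alive.
export function scheduleDaily(
  hour: number,
  run: (data: { timestamp: Date }) => Promise<void>,
  after: Date = new Date()
): void {
  const target = nextRunAt(after, hour);
  setTimeout(() => {
    run({ timestamp: new Date() }).catch((error) => console.error("Scheduled run failed:", error));
    // Reschedule from no earlier than `target` so an early timer cannot fire twice.
    scheduleDaily(hour, run, new Date(Math.max(target.getTime(), Date.now())));
  }, target.getTime() - Date.now());
}
```

For example, `scheduleDaily(9, (data) => handler(data, context))` would cover a "daily email summary at 9am" request, but runs are missed while the process is stopped.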

## Reference

See the full specification, `LISTENERS_SPEC.md` in the project root, for details on:
- All event types
- Complete type definitions
- ListenersManager implementation
- Advanced examples
- Error handling patterns
