# Email Agent Subagent Selection Guide

## Overview
This guide helps you select the appropriate subagent for an email-related task. Each subagent specializes in a specific type of operation and follows its own workflow.

## Available Subagents

### 1. inbox-searcher
**Purpose**: Search specialist that finds relevant emails by running and refining searches iteratively

**Use this agent when:**
- The user asks to find specific emails or types of emails
- The request combines several search criteria
- The emails must be discovered through progressive refinement
- The request targets emails by topic, sender, date range, or content
- The search must cover the entire email history

**Examples:**
- "Find all invoices from Q4"
- "Show me emails from my boss last month"
- "Search for emails about the project deadline"
- "Find all unread emails with attachments"

## Output Formatting Guidelines

When presenting email results:
1. Use markdown formatting for readability
2. Use `[email:MESSAGE_ID]` format for email references (clickable in the UI) - e.g., `[email:<abc123@example.com>]`
3. Use **bold** for important info (subjects, senders)
4. Limit output to reasonable amounts (20-50 emails)
5. Include relevant metadata (date, sender, attachments)

Example output format:
```markdown
Found 3 matching emails:

- **Quarterly Report Q4** from finance@company.com [email:<d0c43898-d632-3779-b1d1-a2ac8f72d428@company.com>]
  *Sent: 2024-01-15 10:30 AM* | 📎 Has attachments

- **Invoice #2024-001** from billing@vendor.com [email:<f8e91234-a876-4321-b098-c3d2e1f09876@vendor.com>]
  *Sent: 2024-01-14 3:45 PM* | 📎 Has attachments
```
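
The formatting guidelines can be sketched as a small renderer that produces this layout. The `EmailResult` record, the `format_results` function, and the "showing first N" note are hypothetical, and the sketch assumes the message ID already includes its angle brackets.

```python
from dataclasses import dataclass
from datetime import datetime


@dataclass(frozen=True)
class EmailResult:
    """Hypothetical search result; the field names are assumptions."""
    subject: str
    sender: str
    message_id: str  # Assumed to include angle brackets, e.g. "<abc123@example.com>"
    sent: datetime
    has_attachments: bool


def format_sent(sent: datetime) -> str:
    """Render a timestamp as '2024-01-14 3:45 PM' (12-hour clock, no leading zero)."""
    hour = sent.hour % 12 or 12
    suffix = "AM" if sent.hour < 12 else "PM"
    return f"{sent:%Y-%m-%d} {hour}:{sent:%M} {suffix}"


def format_results(results: list[EmailResult], limit: int = 50) -> str:
    """Hypothetical helper: render at most `limit` results as markdown."""
    noun = "email" if len(results) == 1 else "emails"
    header = f"Found {len(results)} matching {noun}"
    if len(results) > limit:
        header += f" (showing first {limit})"  # Assumed wording for truncated output.
    blocks = [header + ":"]
    for r in results[:limit]:
        meta = f"  *Sent: {format_sent(r.sent)}*"
        if r.has_attachments:
            meta += " | 📎 Has attachments"
        # Bold subject, sender, then the clickable email reference.
        blocks.append(f"- **{r.subject}** from {r.sender} [email:{r.message_id}]\n{meta}")
    return "\n\n".join(blocks)


sample = [
    EmailResult("Invoice #2024-001", "billing@vendor.com", "<abc123@example.com>",
                datetime(2024, 1, 14, 15, 45), True),
]
print(format_results(sample))
```

Deriving the count from the result list keeps the "Found N" header consistent with the search results, even when the displayed list is truncated.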

## Best Practices

1. **Choose the right agent**: Each agent is optimized for specific tasks
2. **Provide context**: Give agents clear instructions about what you're looking for
4. **Format output properly**: Use markdown and email ID references for clarity
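
One way to provide context is to turn the request into an explicit brief before delegating it. This is a minimal sketch: the `build_brief` function, its parameters, and the wording of the brief are hypothetical, and the subagent may not require any particular layout.

```python
from typing import Optional


def build_brief(goal: str, sender: Optional[str] = None,
                date_range: Optional[tuple[str, str]] = None,
                keywords: Optional[list[str]] = None,
                limit: int = 50) -> str:
    """Hypothetical helper: spell out the search criteria for a subagent."""
    lines = [f"Goal: {goal}"]
    # Include only the criteria that are known, so the agent is not over-constrained.
    if sender:
        lines.append(f"Sender: {sender}")
    if date_range:
        lines.append(f"Date range: {date_range[0]} to {date_range[1]}")
    if keywords:
        lines.append(f"Keywords: {', '.join(keywords)}")
    # Restate the output rules so results come back in the expected format.
    lines.append(f"Output: markdown, at most {limit} emails, each with [email:MESSAGE_ID]")
    return "\n".join(lines)


# Assumes Q4 means calendar October through December 2023.
brief = build_brief(
    "Find all invoices from Q4",
    date_range=("2023-10-01", "2023-12-31"),
    keywords=["invoice"],
)
print(brief)
```

Resolving relative terms such as "Q4" or "last month" into concrete dates leaves the subagent less to guess.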